# Month-End Closer: managed-agent template

## Overview

Prepares accruals, roll-forwards, and variance commentary for the month-end close. It shares its source with the [`month-end-closer`](../../plugins/agent-plugins/month-end-closer) Cowork plugin; this directory is the Managed Agent cookbook for `POST /v1/agents`.

## Deploy

```bash
# Run from this directory: the script path is relative to it.
export ANTHROPIC_API_KEY=sk-ant-...
export GL_MCP_URL=...   # GL MCP server endpoint
../../scripts/deploy-managed-agent.sh month-end-closer
```
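
To fail fast when either variable was never exported, a small guard can run ahead of the deploy script. This is a minimal sketch: `preflight` is a hypothetical helper, not part of the repo, and it assumes the two variables above are the only ones the script needs.

```bash
# Hypothetical helper (not shipped with this cookbook).
# Reports each named variable that is unset or empty; returns 1 if any are.
preflight() {
  missing=0
  for name in "$@"; do
    # printenv sees only exported variables, which is what a child script inherits.
    if [ -z "$(printenv "$name")" ]; then
      echo "missing: $name" >&2
      missing=1
    fi
  done
  return "$missing"
}
```

Usage: `preflight ANTHROPIC_API_KEY GL_MCP_URL && ../../scripts/deploy-managed-agent.sh month-end-closer`.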

## Steering events

See [`steering-examples.json`](./steering-examples.json) for example events.

## Security & handoffs

Supporting invoices and vendor statements are untrusted input. Three-tier isolation keeps the tier that reads them away from write tools and connectors:

| Tier | Touches untrusted docs? | Tools | Connectors |
|---|---|---|---|
| **`ledger-reader`** | **Yes** | `Read`, `Grep` only | None |
| `rollforward` / Orchestrator | No | `Read`, `Grep`, `Glob`, `Agent` | internal-gl (read-only) |
| **`poster`** (Write-holder) | No | `Read`, `Write`, `Edit` | None |
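
The table implies two invariants: a tier that touches untrusted docs gets no write tools, no `Agent` tool, and no connector; and no tier holds both write tools and a connector. A minimal sketch of checking them follows. The pipe-delimited policy format and the `check_isolation` helper are hypothetical, not the cookbook's config format.

```bash
# Hypothetical format, transcribed from the table: name|untrusted|tools|connector
tiers='ledger-reader|yes|Read,Grep|none
rollforward|no|Read,Grep,Glob,Agent|internal-gl
poster|no|Read,Write,Edit|none'

# Hypothetical helper: reads policy rows on stdin, exits 1 on any violation.
check_isolation() {
  awk -F'|' '
    {
      tools     = "," $3 ","                    # pad so whole tool names match
      writes    = (tools ~ /,(Write|Edit),/)
      delegates = (tools ~ /,Agent,/)
      connected = ($4 != "none")
    }
    $2 == "yes" && (writes || delegates || connected) {
      print "violation: " $1 " reads untrusted docs with extra privileges"; bad = 1
    }
    writes && connected {
      print "violation: " $1 " holds both write tools and a connector"; bad = 1
    }
    END { if (!bad) print "isolation ok"; exit bad + 0 }
  '
}

printf '%s\n' "$tiers" | check_isolation   # prints "isolation ok"
```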

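`poster` produces `./out/close-package-<entity>-<period>.xlsx`. Journal-entry (JE) drafts are staged, not posted to the general ledger (GL): `poster` has no connector, and the only GL connector is read-only.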
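
One way to fill in that path pattern is sketched here. The `close_package_path` helper, the allowed entity characters, the `YYYY-MM` period format, and the sample values are all assumptions for illustration.

```bash
# Hypothetical helper: builds the close-package path from entity and period.
close_package_path() {
  entity=$1
  period=$2
  # Assumption: entity codes use only letters, digits, "_" and "-".
  case "$entity" in
    ''|*[!A-Za-z0-9_-]*) echo "invalid entity: $entity" >&2; return 1 ;;
  esac
  # Assumption: periods are formatted as YYYY-MM.
  case "$period" in
    [0-9][0-9][0-9][0-9]-0[1-9]|[0-9][0-9][0-9][0-9]-1[0-2]) ;;
    *) echo "invalid period: $period" >&2; return 1 ;;
  esac
  printf './out/close-package-%s-%s.xlsx\n' "$entity" "$period"
}

# Hypothetical entity and period.
close_package_path US01 2025-03   # prints ./out/close-package-US01-2025-03.xlsx
```

Rejecting `/` and `.` in both arguments means the resulting path cannot point outside `./out/`.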

**Handoff:** this agent receives `handoff_request` events from `gl-reconciler`, carrying verified reconciliation breaks to fold into the close commentary.
